# Agents

A minimal educational implementation of LLM agents using the Claude API.

> **Note:** This is NOT an SDK. It is a reference implementation of key concepts.

## Overview & Core Components

This repo demonstrates how to [build effective agents](https://www.anthropic.com/engineering/building-effective-agents) with the Claude API. It shows how sophisticated AI behaviors can emerge from a simple foundation: LLMs using tools in a loop. The implementation is not prescriptive: the core logic is under 300 lines of code and deliberately omits production features. Feel free to translate these patterns to your own language and production stack ([Claude Code](https://docs.claude.com/en/docs/agents-and-tools/claude-code/overview) can help!).
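
To make "tools in a loop" concrete, here is a minimal sketch rather than the code in this repo. The names `run_loop`, `fake_model`, `add`, and `max_turns` are hypothetical, and a scripted function stands in for the Claude API so the example runs offline. The `tool_use` and `tool_result` blocks follow the shape used by the Messages API.

```python
from typing import Any, Callable

Block = dict[str, Any]
Message = dict[str, Any]


def run_loop(  # Hypothetical helper, not part of this repo
    call_model: Callable[[list[Message]], list[Block]],
    tools: dict[str, Callable[..., str]],
    prompt: str,
    max_turns: int = 10,  # Assumed safety cap on the number of model calls
) -> str:
    messages: list[Message] = [{"role": "user", "content": prompt}]
    for _ in range(max_turns):
        blocks = call_model(messages)
        messages.append({"role": "assistant", "content": blocks})

        calls = [b for b in blocks if b["type"] == "tool_use"]
        if not calls:
            # No tool was requested, so the text is the final answer
            return "".join(b["text"] for b in blocks if b["type"] == "text")

        # Run each requested tool and send the results back as a user message
        results = [
            {
                "type": "tool_result",
                "tool_use_id": call["id"],
                "content": tools[call["name"]](**call["input"]),
            }
            for call in calls
        ]
        messages.append({"role": "user", "content": results})
    raise RuntimeError("agent did not finish within max_turns")


def fake_model(messages: list[Message]) -> list[Block]:
    """Hypothetical stand-in for the API: requests one tool, then answers."""
    last = messages[-1]["content"]
    if isinstance(last, str):
        return [{"type": "tool_use", "id": "call_1", "name": "add", "input": {"a": 2, "b": 3}}]
    return [{"type": "text", "text": f"The sum is {last[0]['content']}."}]


answer = run_loop(fake_model, {"add": lambda a, b: str(a + b)}, "What is 2 + 3?")
print(answer)  # The sum is 5.
```

The model decides when the loop ends: it keeps going for as long as the reply requests a tool. The implementation in this repo splits these responsibilities across modules.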

It contains three components:

- `agent.py`: Manages Claude API interactions and tool execution
- `tools/`: Tool implementations (both native and MCP tools)
- `utils/`: Utilities for message history and MCP server connections
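
Message history needs some care because every `tool_result` block refers to an earlier `tool_use` block by id. The sketch below shows one possible way to keep history bounded without splitting such a pair. The `History` class and its `max_exchanges` limit are assumptions for illustration, and the helper in `utils/` may work differently.

```python
from typing import Any

Message = dict[str, Any]


class History:  # Hypothetical class, not the one in utils/
    def __init__(self, max_exchanges: int = 5) -> None:
        self.max_exchanges = max_exchanges  # Assumed to be at least 1
        self.exchanges: list[list[Message]] = []

    def add(self, role: str, content: Any) -> None:
        # Assumption: a plain-text user message starts a new exchange
        if role == "user" and isinstance(content, str):
            self.exchanges.append([])
            # Drop whole exchanges so tool calls stay with their results
            del self.exchanges[: -self.max_exchanges]
        self.exchanges[-1].append({"role": role, "content": content})

    def to_messages(self) -> list[Message]:
        """Flatten the kept exchanges into a single message list."""
        return [message for exchange in self.exchanges for message in exchange]


history = History(max_exchanges=1)
history.add("user", "First question")
history.add("assistant", [{"type": "text", "text": "First answer"}])
history.add("user", "Second question")
history.add("assistant", [{"type": "tool_use", "id": "call_1", "name": "think", "input": {}}])
history.add("user", [{"type": "tool_result", "tool_use_id": "call_1", "content": "ok"}])

print([m["role"] for m in history.to_messages()])  # ['user', 'assistant', 'user']
```

Counting exchanges keeps the sketch short; a token budget would track the model's context window more closely.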

## Usage

```python
from agents.agent import Agent
from agents.tools.think import ThinkTool

# Create an agent with both local tools and MCP server tools
agent = Agent(
    name="MyAgent",
    system="You are a helpful assistant.",
    tools=[ThinkTool()],  # Local tools
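    mcp_servers=[  # MCP servers that provide additional tools
        {
            "type": "stdio",  # Communicate over stdin/stdout
            "command": "python",
            "args": ["-m", "mcp_server"],  # Replace with your MCP server module
        },
    ],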
)

# Run the agent
response = agent.run("What should I consider when buying a new laptop?")
```
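
To display a Messages API reply, you will usually want only its text. This minimal sketch works on a Messages API response, whose `content` is a list of typed blocks. The `response_text` helper and the stub response are hypothetical.

```python
from types import SimpleNamespace
from typing import Any


def response_text(response: Any) -> str:  # Hypothetical helper
    """Join the text blocks of a response, skipping any other block types."""
    # response.content is a list of blocks with a `type` attribute
    return "\n".join(block.text for block in response.content if block.type == "text")


# Stub standing in for a Messages API response
stub = SimpleNamespace(
    content=[
        SimpleNamespace(type="text", text="Start with your budget."),
        SimpleNamespace(type="tool_use", name="think", input={}),
        SimpleNamespace(type="text", text="Then compare battery life."),
    ]
)
print(response_text(stub))
```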

From this foundation, you can add domain-specific tools, optimize performance, or implement custom response handling. The code is deliberately unopinionated: it provides a backbone of fundamentals to get you started.
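
As a rough illustration, a domain-specific tool pairs a definition the model reads (`name`, `description`, and a JSON Schema `input_schema`, as in the Claude API) with the code that runs it. `TotalCostTool`, `definition`, and `execute` are hypothetical names; use `ThinkTool` in `tools/` as the reference for the interface `Agent` actually expects.

```python
from typing import Any


class TotalCostTool:  # Hypothetical tool; adapt it to the interface in tools/
    name = "total_cost"
    description = "Compute the total price of an item including sales tax."
    input_schema: dict[str, Any] = {
        "type": "object",
        "properties": {
            "price": {"type": "number", "description": "Price before tax"},
            "tax_rate": {"type": "number", "description": "Fraction, e.g. 0.08 for 8%"},
        },
        "required": ["price", "tax_rate"],
    }

    def definition(self) -> dict[str, Any]:
        """Return the description of this tool that is sent to the model."""
        return {
            "name": self.name,
            "description": self.description,
            "input_schema": self.input_schema,
        }

    def execute(self, price: float, tax_rate: float) -> str:
        """Run the tool and return a string for the model to read."""
        if price < 0 or tax_rate < 0:
            # Report bad input as text so the model can retry with new arguments
            return "Error: price and tax_rate must be non-negative."
        return f"{price * (1 + tax_rate):.2f}"


tool = TotalCostTool()
print(tool.execute(price=1000, tax_rate=0.08))  # 1080.00
```

The model chooses tools based on their definitions, so a precise `description` matters as much as the logic in `execute`.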

## Requirements

- Python 3.10+
- Claude API key (set as the `ANTHROPIC_API_KEY` environment variable)
- `anthropic` Python library, 2.0 or later but below 3.0
- `mcp` Python library, 2.0 or later

```bash
pip install "anthropic>=2.0.0,<3" "mcp>=2.0"
```
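
A quick preflight check can catch a missing key or package before the first run. This is an optional sketch: `missing_requirements` is a hypothetical helper, and it only checks that packages can be found, not which versions are installed.

```python
import os
import sys
from collections.abc import Mapping
from importlib.util import find_spec


def missing_requirements(  # Hypothetical helper, not part of this repo
    env: Mapping[str, str] = os.environ,
    packages: tuple[str, ...] = ("anthropic", "mcp"),
) -> list[str]:
    """Return a description of each unmet requirement."""
    problems = []
    if sys.version_info < (3, 10):
        problems.append("Python 3.10+ is required")
    if not env.get("ANTHROPIC_API_KEY"):
        problems.append("ANTHROPIC_API_KEY is not set")
    # find_spec returns None when a top-level package cannot be found
    problems += [f"{name} is not installed" for name in packages if find_spec(name) is None]
    return problems


print(missing_requirements() or "All requirements found")
```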
